# Claude.ai MCP Integration

This repository is the communication hub for **MCP (Model Context Protocol) integration in Claude.ai**. Use it to stay updated on technical changes and to report bugs or request features.

## How to Stay Updated

**For announcements only** (low noise):
1. Go to [Discussions](../../discussions)
2. Select the **Announcements** category
3. Open any post in the list and click **Subscribe**

You'll be notified of:
- Protocol changes (Server-Sent Events (SSE) deprecation, Streamable HTTP updates)
- Session behavior changes
- New MCP capabilities
- Breaking changes and deprecations
- Security updates

## Report a Bug or Request a Feature

Use [Issues](../../issues/new/choose) to:
- Report bugs with MCP servers or integrations
- Request new features or improvements

## What This Covers

- **Integrations** - Connecting MCP servers to Claude.ai
- **Session Management** - Initialization, reconnection, and lifecycle behavior
- **Protocol Support** - SSE, Streamable HTTP, and changes to transport support
- **Tool & Resource Handling** - How Claude.ai discovers and invokes MCP tools
- **OAuth & Authentication** - Token handling for MCP servers
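
These areas map onto steps of a typical MCP exchange. The following is a minimal sketch, assuming the Streamable HTTP transport and the `2025-03-26` protocol revision. It builds the JSON-RPC messages for initialization, tool discovery, and tool invocation, plus the HTTP headers that carry the token and session ID. It illustrates the protocol shape only and is not Claude.ai's implementation. The helper functions, the client name `example-client`, the `echo` tool, and the token and session values are all hypothetical.

```python
import json
from itertools import count
from typing import Any, Optional

# Assumption: protocol revision chosen for illustration.
PROTOCOL_VERSION = "2025-03-26"

_ids = count(1)  # Each JSON-RPC request gets a unique id.


def request(method: str, params: Optional[dict] = None) -> dict[str, Any]:
    """Hypothetical helper: build a JSON-RPC request (expects a response)."""
    message: dict[str, Any] = {"jsonrpc": "2.0", "id": next(_ids), "method": method}
    if params is not None:
        message["params"] = params
    return message


def notification(method: str) -> dict[str, Any]:
    """Hypothetical helper: build a JSON-RPC notification (no id, no response)."""
    return {"jsonrpc": "2.0", "method": method}


def headers(token: str, session_id: Optional[str] = None) -> dict[str, str]:
    """Hypothetical helper: HTTP headers for a Streamable HTTP POST."""
    result = {
        "Content-Type": "application/json",
        # The server may answer with plain JSON or with an SSE stream.
        "Accept": "application/json, text/event-stream",
        "Authorization": f"Bearer {token}",
    }
    if session_id is not None:
        # Sent back only if the server assigned a session during initialization.
        result["Mcp-Session-Id"] = session_id
    return result


messages = [
    # Session management: negotiate the version, then confirm initialization.
    request("initialize", {
        "protocolVersion": PROTOCOL_VERSION,
        "capabilities": {},
        "clientInfo": {"name": "example-client", "version": "0.1.0"},  # hypothetical
    }),
    notification("notifications/initialized"),
    # Tool handling: discover tools, then invoke a hypothetical "echo" tool.
    request("tools/list"),
    request("tools/call", {"name": "echo", "arguments": {"text": "hello"}}),
]

for message in messages:
    print(json.dumps(message))

# Placeholder token and session values, for illustration only.
print(headers("placeholder-token", session_id="placeholder-session"))
```

Noting which of these steps fails can make a bug report easier to reproduce. Redact real tokens before sharing any request.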

## What This Does NOT Cover

- The MCP specification itself → [modelcontextprotocol/specification](https://github.com/modelcontextprotocol/specification)
- MCP SDKs → [modelcontextprotocol](https://github.com/modelcontextprotocol)
- General Claude.ai issues (non-MCP) → [support.anthropic.com](https://support.anthropic.com)

## Resources

- [MCP Specification](https://spec.modelcontextprotocol.io)
- [MCP Directory](https://www.claudemcp.com)

## License

Use is subject to [Anthropic's Commercial Terms of Service](https://www.anthropic.com/legal/commercial-terms).
