# Security Policy

## Reporting Security Issues

If you discover a security vulnerability in Claude.ai or its Model Context Protocol (MCP) integration, please report it through Anthropic's responsible disclosure program:

**https://www.anthropic.com/responsible-disclosure**

Please do not report security vulnerabilities through public GitHub issues.

## Scope

This repository hosts announcements and community feedback about MCP integration in Claude.ai. In-scope security issues include:

- Vulnerabilities in Claude.ai's MCP Connector
- Authentication or authorization bypasses in MCP integrations
- Data exposure through MCP tools or resources

## Out of Scope

- Issues with the MCP specification (report to [modelcontextprotocol/specification](https://github.com/modelcontextprotocol/specification))
- Issues with third-party MCP servers (report to the server maintainer)
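- General Claude.ai security issues unrelated to MCP (outside this repository's scope, but still report them through Anthropic's responsible disclosure program)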
